# Notion API — Endpoint & Object Reference

All requests go to `https://api.notion.com/v1/` with these headers:

```
Authorization: Bearer ${NOTION_API_KEY}
Notion-Version: 2025-09-03
Content-Type: application/json          # on any request with a body
```

Official docs: `https://developers.notion.com/reference`.
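
A minimal sketch of sending these headers with only the Python standard library. `build_request` and
`call` are hypothetical helper names, not part of any Notion SDK. It assumes the token is in the
`NOTION_API_KEY` environment variable and that IDs passed as query params may already be
percent-encoded.

```python
import json
import os
import urllib.parse
import urllib.request

BASE_URL = "https://api.notion.com/v1"


def build_request(method, path, body=None, params=None, token=None):
    """Hypothetical helper: build (but do not send) one Notion API request."""
    url = BASE_URL + path
    if params:
        # doseq=True repeats list-valued params such as filter_properties.
        # Assumption: safe="%" avoids double-encoding already-escaped IDs.
        url += "?" + urllib.parse.urlencode(params, doseq=True, safe="%")
    headers = {
        "Authorization": f"Bearer {token or os.environ['NOTION_API_KEY']}",
        "Notion-Version": "2025-09-03",
    }
    data = None
    if body is not None:
        # Content-Type is only needed when there is a body.
        data = json.dumps(body).encode("utf-8")
        headers["Content-Type"] = "application/json"
    return urllib.request.Request(url, data=data, headers=headers, method=method)


def call(method, path, body=None, params=None):
    """Hypothetical helper: send the request and decode the JSON response."""
    with urllib.request.urlopen(build_request(method, path, body, params)) as resp:
        return json.load(resp)
```

Retries and rate-limit handling are left out; 4xx and 5xx responses surface as
`urllib.error.HTTPError`.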

## Table of contents

- [Endpoints](#endpoints)
- [Rich text objects](#rich-text-objects)
- [Block types](#block-types)
- [Property types & filter conditions](#property-types--filter-conditions)
- [Parent objects](#parent-objects)

---

## Endpoints

### Search

- **`POST /search`** — Body: `{query, filter:{property:"object", value:"page"|"data_source"}, sort:{direction, timestamp:"last_edited_time"}, start_cursor, page_size}`. Matches titles only. Omit `query` to list all accessible objects.
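
A sketch of draining search results with cursor pagination. `call(method, path, body=None, params=None)`
is a hypothetical function that sends one authenticated request and returns the decoded JSON;
`search_all` is also a made-up name. It assumes list responses carry `results`, `has_more`, and
`next_cursor`.

```python
def search_all(call, query=None, kind=None):
    """Hypothetical helper: yield every search hit; kind is "page" or "data_source"."""
    body = {"page_size": 100}
    if query:
        body["query"] = query  # omitted entirely to list all accessible objects
    if kind:
        body["filter"] = {"property": "object", "value": kind}
    while True:
        # Assumption: response shape is {results, has_more, next_cursor}.
        resp = call("POST", "/search", body=body)
        yield from resp["results"]
        if not resp["has_more"]:
            return
        # For POST endpoints the cursor goes in the body, not the query string.
        body = {**body, "start_cursor": resp["next_cursor"]}
```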

### Pages

- **`POST /pages`** — Create. Body: `{parent, properties, children?, icon?, cover?}`. `parent` is a `data_source_id` (row) or `page_id` (sub-page). `children` max 100 blocks.
- **`GET /pages/{id}`** — Page metadata and properties. Does not include the page body; use `GET /blocks/{id}/children` with the page ID for that. Query param: `filter_properties` (repeat to select a subset).
- **`PATCH /pages/{id}`** — Update. Body: `{properties?, archived?, icon?, cover?}`. Properties not in the body are left unchanged.
- **`GET /pages/{id}/properties/{property_id}`** — Retrieve a single property's value. Needed for large values: `rich_text`/`title` >25 items, `relation` >25 refs, `people` >25, `rollup` full results. Paginated.
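
One way to create a row and to read a large `relation` in full. The function names, the `call`
argument (a hypothetical request function returning decoded JSON), and the property names `Name` and
`Status` are assumptions. So is the paginated response shape, where each entry in `results` holds
one reference under `relation`.

```python
def create_row(call, data_source_id, name, status):
    """Hypothetical helper: create a row; "Name" and "Status" are assumed property names."""
    body = {
        "parent": {"type": "data_source_id", "data_source_id": data_source_id},
        "properties": {
            "Name": {"title": [{"text": {"content": name}}]},
            "Status": {"status": {"name": status}},
        },
    }
    return call("POST", "/pages", body=body)


def all_relation_ids(call, page_id, property_id):
    """Hypothetical helper: collect every related page ID, past the 25-ref cutoff."""
    path = f"/pages/{page_id}/properties/{property_id}"
    ids, params = [], {}
    while True:
        resp = call("GET", path, params=params)
        # Assumption: each result looks like {"relation": {"id": ...}, ...}.
        ids.extend(item["relation"]["id"] for item in resp["results"])
        if not resp["has_more"]:
            return ids
        params = {"start_cursor": resp["next_cursor"]}
```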

### Databases & data sources

A database is a container; each of its data sources owns a schema and rows. Get the data source ID
from `GET /databases/{id}` → `data_sources[].id`.

- **`GET /databases/{id}`** — The container: `title`, `description`, `parent`, `is_inline`, `data_sources: [{id, name}]`. No schema here.
- **`POST /databases`** — Create a database. Body: `{parent:{page_id}, title, initial_data_source:{properties}}`. `properties` must include exactly one `title` type.
- **`PATCH /databases/{id}`** — Update container-level attributes: `title`, `description`, `icon`, `is_inline`, `parent`.
- **`GET /data_sources/{id}`** — Schema: `title`, `description`, `properties{}`, `parent` (the database), `database_parent`.
- **`POST /data_sources/{id}/query`** — Body: `{filter?, sorts?, start_cursor?, page_size?}`. Query param: `filter_properties` (repeatable `?filter_properties=PROPERTY_ID`). Returns page objects.
- **`POST /data_sources`** — Add another data source to an existing database. Body: `{parent:{database_id}, title?, properties}`.
- **`PATCH /data_sources/{id}`** — Update schema (`properties`), `title`, or trash status. Set a property to `null` to delete it.
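
The database-to-data-source lookup followed by a query can be sketched as below. `call` is a
hypothetical request function returning decoded JSON, both helper names are invented, and the
`results` / `has_more` / `next_cursor` response fields are assumed.

```python
def sole_data_source_id(call, database_id):
    """Hypothetical helper: resolve a database that has exactly one data source."""
    sources = call("GET", f"/databases/{database_id}")["data_sources"]
    if len(sources) != 1:
        names = [s["name"] for s in sources]
        raise ValueError(f"expected one data source, found {names}")
    return sources[0]["id"]


def query_rows(call, database_id, row_filter=None):
    """Hypothetical helper: yield every row (page object) matching row_filter."""
    path = f"/data_sources/{sole_data_source_id(call, database_id)}/query"
    body = {"page_size": 100}
    if row_filter:
        body["filter"] = row_filter
    while True:
        # Assumption: response shape is {results, has_more, next_cursor}.
        resp = call("POST", path, body=body)
        yield from resp["results"]
        if not resp["has_more"]:
            return
        body = {**body, "start_cursor": resp["next_cursor"]}
```

Raising on multiple data sources is a deliberate choice: silently taking the first one could query
the wrong schema.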

### Blocks

- **`GET /blocks/{id}`** — One block.
- **`GET /blocks/{id}/children`** — List direct children. Params: `start_cursor`, `page_size` (≤100). Recurse on `has_children: true`.
- **`PATCH /blocks/{id}/children`** — Append blocks at the end, or directly after an existing child when `after` is set. Body: `{children: [...], after?: "BLOCK_ID"}`. Max 100 blocks per request.
- **`PATCH /blocks/{id}`** — Update a block's content. Body: `{<type>: {...}, archived?}`. Cannot change a block's `type`.
- **`DELETE /blocks/{id}`** — Archive (soft-delete). Restore with `PATCH /blocks/{id}` and body `{"archived": false}`.
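
A sketch of the two patterns these endpoints usually need: a depth-first walk of a page body, and
appending in batches of 100. The helper names and `call` (a request function returning decoded JSON)
are hypothetical, and the list response fields `results`, `has_more`, and `next_cursor` are assumed.

```python
def list_children(call, block_id):
    """Hypothetical helper: yield the direct children of a block or page."""
    params = {"page_size": 100}
    while True:
        # Assumption: response shape is {results, has_more, next_cursor}.
        resp = call("GET", f"/blocks/{block_id}/children", params=params)
        yield from resp["results"]
        if not resp["has_more"]:
            return
        params = {**params, "start_cursor": resp["next_cursor"]}


def walk(call, block_id, depth=0):
    """Hypothetical helper: yield (depth, block) pairs in document order."""
    for block in list_children(call, block_id):
        yield depth, block
        # Do not descend into sub-pages or databases; stay within this page's body.
        if block["has_children"] and block["type"] not in ("child_page", "child_database"):
            yield from walk(call, block["id"], depth + 1)


def append_all(call, block_id, blocks):
    """Hypothetical helper: append a list of blocks, at most 100 per request."""
    for start in range(0, len(blocks), 100):
        batch = blocks[start:start + 100]
        call("PATCH", f"/blocks/{block_id}/children", body={"children": batch})
```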

### Users

- **`GET /users`** — List all users (people + bots) in the workspace. Params: `start_cursor`, `page_size`.
- **`GET /users/{id}`** — One user.
- **`GET /users/me`** — The integration's bot user. Good for auth sanity checks.
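
A small sketch of the auth check and of separating people from bots. `call` (a request function
returning decoded JSON) and both helper names are hypothetical; it assumes user objects carry a
`type` of `"person"` or `"bot"` and that list responses use `results` / `has_more` / `next_cursor`.

```python
def bot_user_id(call):
    """Hypothetical helper: confirm the token works and return the bot user's ID."""
    return call("GET", "/users/me")["id"]


def list_people(call):
    """Hypothetical helper: return workspace users, leaving out bots."""
    people, params = [], {"page_size": 100}
    while True:
        resp = call("GET", "/users", params=params)
        # Assumption: type is "person" or "bot".
        people.extend(u for u in resp["results"] if u.get("type") == "person")
        if not resp["has_more"]:
            return people
        params = {**params, "start_cursor": resp["next_cursor"]}
```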

### Comments

- **`GET /comments`** — List comments on a block. Params: `block_id` (required), `start_cursor`, `page_size`.
- **`POST /comments`** — Create. Body: `{parent:{page_id}, rich_text}` to comment on a page, or `{discussion_id, rich_text}` to reply to a thread. Requires the "comment" capability.
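
The two create-comment bodies are alternatives, so a builder can enforce that exactly one target is
given. `comment_body` is a hypothetical name; this is only a sketch of the request body.

```python
def comment_body(text, page_id=None, discussion_id=None):
    """Hypothetical helper: build the body for POST /comments."""
    if (page_id is None) == (discussion_id is None):
        raise ValueError("pass exactly one of page_id or discussion_id")
    body = {"rich_text": [{"text": {"content": text}}]}
    if page_id is not None:
        body["parent"] = {"page_id": page_id}  # new comment on a page
    else:
        body["discussion_id"] = discussion_id  # reply in an existing thread
    return body
```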

---

## Rich text objects

Most text in Notion (block content, page/database titles, `rich_text` properties) is an **array of
rich-text objects**. Each object has a `type`, a payload under a key named after that type, and
`annotations`, `plain_text`, and `href` (all three optional when writing).

```json
{
  "type": "text",
  "text": {"content": "Bold link", "link": {"url": "https://example.com"}},
  "annotations": {"bold": true, "italic": false, "strikethrough": false, "underline": false, "code": false, "color": "default"},
  "plain_text": "Bold link",
  "href": "https://example.com"
}
```

Types: `text` (the common case), `mention` (user / page / database / date / link-preview),
`equation` (`{"expression": "e=mc^2"}`). `color` values: `default`, `gray`, `brown`, `orange`,
`yellow`, `green`, `blue`, `purple`, `pink`, `red`, plus a `_background` variant of each (e.g. `red_background`).

When **writing** rich text, the minimal form is `[{"text": {"content": "..."}}]` — `type` defaults
to `text` and annotations default to off. When **reading**, use `plain_text` for display; use
`.text.content` + `.annotations` if you need structure.
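
A minimal sketch of both directions; `span` and `to_plain` are hypothetical helper names.

```python
def span(content, url=None, **annotations):
    """Hypothetical helper (writing): one rich-text object, adding only what is set."""
    obj = {"text": {"content": content}}
    if url:
        obj["text"]["link"] = {"url": url}
    if annotations:
        obj["annotations"] = annotations  # unset annotations default to off
    return obj


def to_plain(rich_text):
    """Hypothetical helper (reading): join plain_text across all object types."""
    return "".join(item["plain_text"] for item in rich_text)


payload = [span("See "), span("Bold link", url="https://example.com", bold=True)]
```

Reading `plain_text` also covers `mention` and `equation` objects, which have no `.text.content`.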

Limits: each `text.content` ≤ 2000 chars, each `text.link.url` ≤ 2000 chars, each
`equation.expression` ≤ 1000 chars, and a `rich_text` array is capped at 100 items.
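
Longer strings can be split across several objects. A sketch, with `chunk_rich_text` as a
hypothetical name.

```python
MAX_CHARS = 2000  # per text.content
MAX_ITEMS = 100   # per rich_text array


def chunk_rich_text(text):
    """Hypothetical helper: split text into rich-text objects within the limits."""
    items = [
        {"text": {"content": text[i:i + MAX_CHARS]}}
        for i in range(0, len(text), MAX_CHARS)
    ]
    if len(items) > MAX_ITEMS:
        raise ValueError("too long for one rich_text array; split across blocks")
    return items
```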

## Block types

Every block has `object: "block"`, `id`, `type`, `has_children`, `created_time`, `last_edited_time`,
and a key named after `type` holding the payload. Common types:

- **`paragraph`** (`{rich_text, color, children?}`)
- **`heading_1` / `heading_2` / `heading_3`** (`{rich_text, color, is_toggleable}`) — Toggleable headings can have children.
- **`bulleted_list_item` / `numbered_list_item`** (`{rich_text, color, children?}`) — Nesting makes sub-items.
- **`to_do`** (`{rich_text, checked, color, children?}`)
- **`toggle`** (`{rich_text, color, children?}`) — Children are hidden/shown.
- **`quote`** (`{rich_text, color, children?}`)
- **`callout`** (`{rich_text, icon, color, children?}`) — `icon`: `{emoji}` or `{external:{url}}`.
- **`code`** (`{rich_text, language, caption}`) — `language`: `bash`, `python`, `javascript`, `json`, `sql`, `plain text`, and ~60 more.
- **`divider`** (`{}`)
- **`table_of_contents`** (`{color}`)
- **`equation`** (`{expression}`) — KaTeX.
- **`bookmark`** (`{url, caption}`)
- **`embed`** (`{url}`)
- **`image` / `video` / `audio` / `file` / `pdf`** (`{type:"external", external:{url}, caption}` or `{type:"file", file:{url, expiry_time}}`) — Notion-hosted (`file`) URLs expire after ~1 h — re-fetch the block. When creating, only `external` is accepted.
- **`link_preview`** (`{url}`) — Read-only. Cannot be created via API.
- **`table`** (`{table_width, has_column_header, has_row_header}`) — Children are `table_row` blocks. Cannot change `table_width` after creation.
- **`table_row`** (`{cells: [[rich_text...], ...]}`) — One inner array per column; the number of cells must equal `table_width`.
- **`column_list` / `column`** (`{children?}`) — `column_list` children are `column`s; columns hold content blocks. Must create with ≥2 columns, each with ≥1 child.
- **`child_page`** (`{title}`) — Read-only marker. Create with `POST /pages` using a `page_id` parent.
- **`child_database`** (`{title}`) — Read-only marker. Create with `POST /databases`.
- **`synced_block`** (`{synced_from: null | {block_id}, children?}`) — `null` = original; `{block_id}` = reference.
- **`breadcrumb`** (`{}`)
- **`unsupported`** (`{}`) — The API can't represent this block type (some templates, buttons, AI blocks). Read-only placeholder.
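
Tables and column lists have the strictest creation rules in this list. A sketch that checks them
before sending, assuming rows and columns are passed inline as `children` inside the payload;
`table_block` and `columns_block` are hypothetical names.

```python
def table_block(rows, header=True):
    """Hypothetical helper: build a table from a list of equal-length string rows."""
    if not rows or any(len(row) != len(rows[0]) for row in rows):
        raise ValueError("need at least one row, all with the same number of cells")
    table_rows = [
        {"type": "table_row",
         "table_row": {"cells": [[{"text": {"content": cell}}] for cell in row]}}
        for row in rows
    ]
    return {"type": "table", "table": {
        "table_width": len(rows[0]),
        "has_column_header": header,
        "has_row_header": False,
        "children": table_rows,  # assumption: rows are created inline
    }}


def columns_block(columns):
    """Hypothetical helper: columns is a list of block lists, one per column."""
    if len(columns) < 2 or not all(columns):
        raise ValueError("need at least 2 columns, each with at least 1 child")
    children = [{"type": "column", "column": {"children": col}} for col in columns]
    return {"type": "column_list", "column_list": {"children": children}}
```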

When **appending** blocks, each element must have `type` and the matching payload key:
`{"type": "paragraph", "paragraph": {"rich_text": [...]}}`. When **updating**, omit `type`.
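
For example, the same `to_do` might be created and later ticked off with these two bodies. The
`block` helper and the task text are made up for illustration, and it is assumed that fields left
out of an update keep their current values.

```python
def block(block_type, **payload):
    """Hypothetical helper: one element of an append request's children array."""
    return {"type": block_type, block_type: payload}


# PATCH /blocks/{parent_id}/children
append_body = {"children": [
    block("to_do", rich_text=[{"text": {"content": "Ship it"}}], checked=False),
    block("divider"),
]}

# PATCH /blocks/{id}: payload key only. Assumption: rich_text is left unchanged.
update_body = {"to_do": {"checked": True}}
```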

## Property types & filter conditions

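A data source's `properties` maps property **name** → `{id, type, <type>: {config}}`. A page's
`properties` maps name → `{id, type, <type>: <value>}`. A filter names the property and nests the
condition under its type: `{"property": "<name>", "<type>": {"<condition>": <value>}}`. Each entry
below gives the page value shape, then the conditions that type supports.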

- **`title`** (`{title: [rich_text...]}`) — `equals`, `does_not_equal`, `contains`, `does_not_contain`, `starts_with`, `ends_with`, `is_empty`, `is_not_empty`
- **`rich_text`** (`{rich_text: [rich_text...]}`) — same as `title`
- **`number`** (`{number: 42}`) — `equals`, `does_not_equal`, `greater_than`, `less_than`, `greater_than_or_equal_to`, `less_than_or_equal_to`, `is_empty`, `is_not_empty`
- **`select`** (`{select: {name, id, color}}`) — `equals`, `does_not_equal`, `is_empty`, `is_not_empty`
- **`multi_select`** (`{multi_select: [{name, id, color}...]}`) — `contains`, `does_not_contain`, `is_empty`, `is_not_empty`
- **`status`** (`{status: {name, id, color}}`) — `equals`, `does_not_equal`, `is_empty`, `is_not_empty`
- **`date`** (`{date: {start, end?, time_zone?}}`) — `equals`, `before`, `after`, `on_or_before`, `on_or_after`, `is_empty`, `is_not_empty`, `past_week`, `past_month`, `past_year`, `this_week`, `next_week`, `next_month`, `next_year` (the relatives take `{}` as value)
- **`people`** (`{people: [{id, ...}...]}`) — `contains`, `does_not_contain`, `is_empty`, `is_not_empty`
- **`files`** (`{files: [{name, type, ...}...]}`) — `is_empty`, `is_not_empty`
- **`checkbox`** (`{checkbox: true}`) — `equals`, `does_not_equal`
- **`url`** (`{url: "https://..."}`) — same as `title`
- **`email` / `phone_number`** (`{email: "..."}` / `{phone_number: "..."}`) — same as `title`
- **`relation`** (`{relation: [{id}...], has_more?}`) — `contains`, `does_not_contain`, `is_empty`, `is_not_empty`
- **`rollup`** (`{rollup: {type, number|date|array, function}}`) — `number`, `date`, `any`, `every`, `none` (nest the target type's condition)
- **`formula`** (`{formula: {type, string|number|boolean|date}}`) — `string`, `number`, `checkbox`, `date` (nest the matching condition)
- **`created_time` / `last_edited_time`** (`{created_time: "ISO8601"}`) — date conditions
- **`created_by` / `last_edited_by`** (`{created_by: {id, ...}}`) — `contains`, `does_not_contain`, `is_empty`, `is_not_empty`
- **`unique_id`** (`{unique_id: {prefix, number}}`) — number conditions
- **`verification`** (read-only)
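
Because each value sits under a key named after its `type`, one function can flatten the common
cases. A partial sketch: `simple_value` is a hypothetical name, it assumes unset single values come
back as `null`, and types it does not handle are returned unchanged.

```python
def simple_value(prop):
    """Hypothetical helper: reduce a page property value to a plain Python value."""
    kind = prop["type"]
    value = prop[kind]
    if value is None:  # assumption: e.g. an unset select, date, or number
        return None
    if kind in ("title", "rich_text"):
        return "".join(item["plain_text"] for item in value)
    if kind in ("select", "status"):
        return value["name"]
    if kind == "multi_select":
        return [option["name"] for option in value]
    if kind == "date":
        return value["start"]  # drops end and time_zone
    if kind in ("people", "relation"):
        return [item["id"] for item in value]
    if kind == "formula":
        return value[value["type"]]  # string, number, boolean, or date
    return value  # number, checkbox, url, email, and anything not handled above
```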

Compound filters: `{"and": [c1, c2, ...]}` and `{"or": [c1, c2, ...]}`, nestable to two levels.

Sorts: `[{"property": "Name", "direction": "ascending"}]` or
`[{"timestamp": "last_edited_time", "direction": "descending"}]`.
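
Putting filters and sorts together, a query body might look like this. The `cond` helper and the
property names `Status`, `Due`, and `Tags` are assumptions for illustration.

```python
def cond(name, prop_type, condition, value):
    """Hypothetical helper: one property filter."""
    return {"property": name, prop_type: {condition: value}}


# Assumed schema. Matches: not done AND (due next week OR tagged urgent).
query_body = {
    "filter": {"and": [
        cond("Status", "status", "does_not_equal", "Done"),
        {"or": [
            cond("Due", "date", "next_week", {}),  # relative dates take {}
            cond("Tags", "multi_select", "contains", "urgent"),
        ]},
    ]},
    "sorts": [
        {"property": "Due", "direction": "ascending"},
        {"timestamp": "last_edited_time", "direction": "descending"},
    ],
}
```

Send it as the body of `POST /data_sources/{id}/query`.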

## Parent objects

Everything has a `parent`. When creating, you set it once; it can't be changed via the API.

- **`{"type": "data_source_id", "data_source_id": "..."}`** — A page that's a database row. Use this when creating rows.
- **`{"type": "database_id", "database_id": "..."}`** — A data source's parent (the container database).
- **`{"type": "page_id", "page_id": "..."}`** — A sub-page or inline database.
- **`{"type": "block_id", "block_id": "..."}`** — A block nested under another block.
- **`{"type": "workspace", "workspace": true}`** — Top-level (read-only; can't create here via API).
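
Every parent stores its value under a key equal to its `type`, so building and reading one is
uniform. A sketch with hypothetical helper names:

```python
def make_parent(kind, object_id):
    """Hypothetical helper: e.g. kind="data_source_id" for a new row."""
    return {"type": kind, kind: object_id}


def parent_ref(obj):
    """Hypothetical helper: return (type, id); id is None for the workspace."""
    parent = obj["parent"]
    kind = parent["type"]
    # The workspace parent holds the boolean true rather than an ID.
    return kind, (None if kind == "workspace" else parent[kind])
```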
